---
title: Claude Fable 5.1
url: https://platform.claude.com/docs/en/models/fable-5-1/overview
description: "Claude Fable 5.1 reference: lifecycle status, model IDs on every platform, context window, output limits, pricing, and migration resources. Claude Fable 5.1 is a legacy model, and Claude Fable 5.2 is the current Fable model."
---

**Legacy.** Released September 1, 2026.

Claude Fable 5.1 is still available, but consider migrating to Claude Fable 5.2. [See Claude Fable 5.2](https://platform.claude.com/docs/en/models/fable-5-2/overview) · [Migrate to Claude Fable 5.2](https://platform.claude.com/docs/en/models/fable-5-2/migration-guide#migrating-from-claude-fable-5-1-to-claude-fable-5-2)

Model ID: `claude-fable-5-1`

Context window: 1M tokens · Max output: 128K tokens · Input pricing: $10 / MTok · Output pricing: $50 / MTok

[Announcement](https://www.anthropic.com/claude-fable-and-mythos-5-1)
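
The following minimal sketch shows where the model ID and the output limit fit in a Messages API request body. It builds the body without sending it. The `build_request` helper and its 4,096-token default are hypothetical, and reading 128K as 128,000 tokens is an assumption.

```python
import json

MODEL_ID = "claude-fable-5-1"
MAX_OUTPUT_TOKENS = 128_000  # Assumption: "128K" means 128,000 tokens.


def build_request(prompt: str, max_tokens: int = 4_096) -> dict:
    """Hypothetical helper: return a single-turn Messages API request body."""
    # Reject values outside the model's output limit before making a request.
    if not 1 <= max_tokens <= MAX_OUTPUT_TOKENS:
        raise ValueError(f"max_tokens must be between 1 and {MAX_OUTPUT_TOKENS}")
    return {
        "model": MODEL_ID,
        "max_tokens": max_tokens,
        "messages": [{"role": "user", "content": prompt}],
    }


print(json.dumps(build_request("Summarize this changelog."), indent=2))
```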

## Claude Fable 5.1 and Claude Mythos 5.1

[Claude Mythos 5.1](https://platform.claude.com/docs/en/models/mythos-5-1/overview) offers the same capabilities, specifications, and pricing as Claude Fable 5.1, but is available only to organizations verified through Anthropic’s verification programs, such as the [Cyber Verification Program](https://support.claude.com/en/articles/14604842). To request access, apply to the program that covers your use case, or contact your Anthropic, AWS, or Google Cloud account team.

## How it compares to the current lineup

| Model | Context | Max output | Price / MTok | Thinking | Default effort | Knowledge cutoff |
| :---- | :---- | :---- | :---- | :---- | :---- | :---- |
| [Claude Fable 5.2](https://platform.claude.com/docs/en/models/fable-5-2/overview) | 1M | 128K | $8 / $40 | Adaptive (always on) | `high` | Jun 2026 |
| **Claude Fable 5.1** (this model) | 1M | 128K | $10 / $50 | Adaptive (always on) | `high` | Jun 2026 |
| [Claude Opus 5.6](https://platform.claude.com/docs/en/models/opus-5-6/overview) | 1M | 128K | $4 / $20 | Adaptive (always on) | `medium` | Oct 2026 |
| [Claude Sonnet 5.6](https://platform.claude.com/docs/en/models/sonnet-5-6/overview) | 1M | 128K | $2 / $10 | Adaptive (always on) | `medium` | Oct 2026 |
| [Claude Haiku 5.5](https://platform.claude.com/docs/en/models/haiku-5-5/overview) | 1M | 128K | From $0.10 / $0.50 | Adaptive | `medium` | Jun 2026 |

* **Context:** On the current tokenizer (introduced with Claude Opus 4.7), 1M tokens is roughly 555k words or 2.5M Unicode characters. Models that predate it fit about 750k words in 1M tokens, or roughly 150k words in 200k tokens.
* **Max output:** Synchronous Messages API limit. On the Message Batches API, Claude Opus 5.5, Claude Opus 5, Claude Sonnet 5.5, Claude Sonnet 5, Claude Haiku 5.5, Claude Opus 4.8, Claude Opus 4.7, Claude Opus 4.6, and Claude Sonnet 4.6 support up to 300k output tokens with the `output-300k-2026-03-24` beta header.
* **Price / MTok:** Base input / output price per million tokens. Batch API requests are 50% off. Prompt cache reads cost 10% of the base input price, except on Claude Fable 5.2, Claude Mythos 5.2, Claude Fable 5.1, and Claude Mythos 5.1 (2.5%) and on Claude Opus 5.6, Claude Opus 5.5, Claude Sonnet 5.6, and Claude Sonnet 5.5 (5%). See [Pricing](https://platform.claude.com/docs/en/about-claude/pricing) for the full list.
* **Thinking:** Adaptive thinking lets the model decide how much to think, steered by `effort`. Extended thinking is the manual mode on earlier models, where you set `budget_tokens` yourself.
* **Default effort:** The default value of the `effort` parameter on the Claude API. Models without a value don’t support the parameter.
* **Knowledge cutoff:** The reliable knowledge cutoff, which is the date through which the model’s knowledge is most extensive and reliable.
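
The word-to-token ratio, base prices, and cache read rates above can be combined into a rough cost comparison. This is a sketch for planning only: the helper names and the example workload are hypothetical, the ratio is an approximation rather than a token count, and cache write costs are ignored. Claude Haiku 5.5 is left out because the table lists only its starting price.

```python
import math

WORDS_PER_MTOK = 555_000  # Approximate ratio on the current tokenizer.

# Model -> (input $/MTok, output $/MTok, cache read price as a share of input).
LINEUP = {
    "Claude Fable 5.2": (8, 40, 0.025),
    "Claude Fable 5.1": (10, 50, 0.025),
    "Claude Opus 5.6": (4, 20, 0.05),
    "Claude Sonnet 5.6": (2, 10, 0.05),
}


def estimate_tokens(words: int) -> int:
    """Hypothetical helper: approximate the token count of a word count."""
    return math.ceil(words * 1_000_000 / WORDS_PER_MTOK)


def request_cost(model: str, tokens_in: int, tokens_out: int, cached: bool) -> float:
    """Hypothetical helper: price in USD, treating input as all cached or all uncached."""
    input_price, output_price, read_share = LINEUP[model]
    input_rate = input_price * read_share if cached else input_price
    return (tokens_in * input_rate + tokens_out * output_price) / 1_000_000


# Hypothetical workload: a 111,000-word document and a 2,000-token reply.
tokens = estimate_tokens(111_000)  # 200,000 tokens
for name in LINEUP:
    uncached = request_cost(name, tokens, 2_000, cached=False)
    cached = request_cost(name, tokens, 2_000, cached=True)
    print(f"{name}: ${uncached:.2f} uncached, ${cached:.2f} cached")
```

Under these assumptions, the request costs $2.10 on Claude Fable 5.1 without caching and $0.15 when the whole input is a cache read, compared with $1.68 and $0.12 on Claude Fable 5.2.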

## Specifications

### Model IDs

| Platform | Model ID |
| :---- | :---- |
| Claude API | `claude-fable-5-1` |
| [Amazon Bedrock](https://platform.claude.com/docs/en/build-with-claude/claude-in-amazon-bedrock) | `anthropic.claude-fable-5-1` |
| [Amazon Bedrock (bedrock-runtime)](https://platform.claude.com/docs/en/build-with-claude/claude-on-amazon-bedrock-legacy) | `global.anthropic.claude-fable-5-1` |
| [Claude Models on Google Cloud (Google managed)](https://platform.claude.com/docs/en/build-with-claude/claude-models-on-google-cloud/google-managed) | `claude-fable-5-1` |
| [Microsoft Foundry](https://platform.claude.com/docs/en/build-with-claude/claude-in-microsoft-foundry) | `claude-fable-5-1` |
| [Claude Platform on AWS](https://platform.claude.com/docs/en/build-with-claude/claude-platform-on-aws) | `claude-fable-5-1` |
| [Claude Models on Google Cloud (Anthropic managed)](https://platform.claude.com/docs/en/build-with-claude/claude-models-on-google-cloud/anthropic-managed) | `claude-fable-5-1` |
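
Only the two Amazon Bedrock entries differ from the base ID, so code that targets several platforms can derive the ID from a prefix. A minimal sketch follows. The platform keys and the `model_id` helper are hypothetical names, not SDK identifiers.

```python
BASE_ID = "claude-fable-5-1"

# Hypothetical platform keys mapped to the prefix each platform's ID carries.
PREFIXES = {
    "claude-api": "",
    "bedrock": "anthropic.",
    "bedrock-runtime": "global.anthropic.",
    "google-cloud-google-managed": "",
    "foundry": "",
    "claude-platform-on-aws": "",
    "google-cloud-anthropic-managed": "",
}


def model_id(platform: str) -> str:
    """Hypothetical helper: return the Claude Fable 5.1 ID for a platform key."""
    if platform not in PREFIXES:
        raise ValueError(f"unknown platform: {platform}")
    return PREFIXES[platform] + BASE_ID


print(model_id("bedrock-runtime"))  # global.anthropic.claude-fable-5-1
```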

### Pricing

| Feature | Value |
| :---- | :---- |
| Input | $10 / MTok |
| Output | $50 / MTok |
| [5m cache write](https://platform.claude.com/docs/en/build-with-claude/prompt-caching) | $12.50 / MTok |
| [1h cache write](https://platform.claude.com/docs/en/build-with-claude/prompt-caching) | $20 / MTok |
| [Cache read](https://platform.claude.com/docs/en/build-with-claude/prompt-caching) | $0.25 / MTok |
| [Batch API](https://platform.claude.com/docs/en/build-with-claude/batch-processing) | 50% discount on input and output |

[Full price list](https://platform.claude.com/docs/en/about-claude/pricing)
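
The rates above can be turned into a cost estimate and a caching break-even point. This sketch uses hypothetical helper and key names. It assumes every cache read lands before the cache entry expires.

```python
import math
from decimal import Decimal

# USD per million tokens. The key names are hypothetical labels.
PRICE = {
    "input": Decimal("10"),
    "output": Decimal("50"),
    "cache_write_5m": Decimal("12.50"),
    "cache_write_1h": Decimal("20"),
    "cache_read": Decimal("0.25"),
}


def estimate_cost(tokens: dict[str, int]) -> Decimal:
    """Hypothetical helper: sum the cost of each token category."""
    total = Decimal(0)
    for kind, count in tokens.items():
        rate = PRICE[kind]
        total += rate * count / 1_000_000
    return total


def reads_to_break_even(write_kind: str) -> int:
    """Hypothetical helper: cache reads needed to recover the write premium."""
    premium = PRICE[write_kind] - PRICE["input"]
    saving_per_read = PRICE["input"] - PRICE["cache_read"]
    return math.ceil(premium / saving_per_read)


usage = {"input": 10_000, "cache_read": 100_000, "output": 2_000}
print(f"${estimate_cost(usage):.3f}")  # $0.225
print(reads_to_break_even("cache_write_5m"))  # 1
print(reads_to_break_even("cache_write_1h"))  # 2
```

Each cache read saves $9.75 / MTok over uncached input. A 5m write costs $2.50 / MTok more than uncached input and pays off after one read, while a 1h write costs $10 / MTok more and pays off after two.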

### Capabilities

| Feature | Value |
| :---- | :---- |
| [Context window](https://platform.claude.com/docs/en/build-with-claude/context-windows) | 1M tokens |
| Max output | 128K tokens |
| [Thinking](https://platform.claude.com/docs/en/build-with-claude/thinking) | Adaptive (always on) |
| [Default effort](https://platform.claude.com/docs/en/build-with-claude/effort) | `high` |
| Input → output | Text and images → text |
| Reliable knowledge cutoff | Jun 2026 |
| Training data cutoff | Jun 2026 |
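
As a sketch of these capabilities in a request, the body below pairs an image with text and optionally overrides the default effort. It builds the body without sending it. The `build_image_request` helper is hypothetical, and placing `effort` under `output_config` is an assumption to confirm against the effort documentation.

```python
import base64
from typing import Optional


def build_image_request(
    png_bytes: bytes, question: str, effort: Optional[str] = None
) -> dict:
    """Hypothetical helper: return a request body with one PNG and one question."""
    image_block = {
        "type": "image",
        "source": {
            "type": "base64",
            "media_type": "image/png",
            "data": base64.b64encode(png_bytes).decode("ascii"),
        },
    }
    body = {
        "model": "claude-fable-5-1",
        "max_tokens": 4_096,  # Illustrative value, well below the 128K limit.
        "messages": [
            {
                "role": "user",
                "content": [image_block, {"type": "text", "text": question}],
            }
        ],
    }
    # Leaving effort unset keeps the model's default of "high".
    if effort is not None:
        # Assumption: effort is nested under output_config.
        body["output_config"] = {"effort": effort}
    return body


# Placeholder bytes stand in for the contents of a real PNG file.
request = build_image_request(b"png", "What does this chart show?", effort="medium")
```

The body sets no thinking field, on the assumption that none is needed when adaptive thinking is always on.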

### Availability

| Feature | Value |
| :---- | :---- |
| [Status](https://platform.claude.com/docs/en/about-claude/model-deprecations) | Active (legacy) |
| Released | September 1, 2026 |
| Retirement | Not sooner than September 1, 2027 |
| Platforms | Claude API, [Amazon Bedrock](https://platform.claude.com/docs/en/build-with-claude/claude-in-amazon-bedrock), [Amazon Bedrock (bedrock-runtime)](https://platform.claude.com/docs/en/build-with-claude/claude-on-amazon-bedrock-legacy), [Claude Models on Google Cloud (Google managed)](https://platform.claude.com/docs/en/build-with-claude/claude-models-on-google-cloud/google-managed), [Microsoft Foundry](https://platform.claude.com/docs/en/build-with-claude/claude-in-microsoft-foundry), [Claude Platform on AWS](https://platform.claude.com/docs/en/build-with-claude/claude-platform-on-aws), [Claude Models on Google Cloud (Anthropic managed)](https://platform.claude.com/docs/en/build-with-claude/claude-models-on-google-cloud/anthropic-managed) |
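
The retirement date is a lower bound rather than a scheduled shutdown, so it can serve as a conservative migration deadline. A minimal sketch of that check follows. The helper names and the 90-day warning window are hypothetical choices.

```python
from datetime import date

# Earliest possible retirement date. The actual date may be later.
EARLIEST_RETIREMENT = date(2027, 9, 1)


def days_remaining(today: date) -> int:
    """Hypothetical helper: days until the earliest retirement date, floored at 0."""
    return max((EARLIEST_RETIREMENT - today).days, 0)


def should_warn(today: date, window_days: int = 90) -> bool:
    """Hypothetical helper: flag when the date is within an assumed warning window."""
    return days_remaining(today) <= window_days


print(days_remaining(date(2026, 9, 1)))  # 365, counted from the release date
```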

## Resources

<CardGroup cols={3}>
  <Card title="Migrate to Claude Fable 5.2" icon="arrows-left-right" href="https://platform.claude.com/docs/en/models/fable-5-2/migration-guide#migrating-from-claude-fable-5-1-to-claude-fable-5-2">
    What changes when moving from Claude Fable 5.1 to Claude Fable 5.2.
  </Card>

  <Card title="Claude Fable 5.2" icon="arrow-right" href="https://platform.claude.com/docs/en/models/fable-5-2/overview">
    The current Fable model: overview, specs, and resources.
  </Card>

  <Card title="Prompting Claude Fable 5.1" icon="lightbulb" href="https://platform.claude.com/docs/en/build-with-claude/prompt-engineering/prompting-claude-fable-5-1">
    Model-specific prompting guidance for long-horizon and agentic work.
  </Card>

  <Card title="Preserved thinking" icon="brain" href="https://platform.claude.com/docs/en/build-with-claude/preserved-thinking">
    When this model’s thinking blocks stay usable after you switch models or change the conversation.
  </Card>

  <Card title="Per-message effort" icon="sliders" href="https://platform.claude.com/docs/en/build-with-claude/effort-per-message">
    Change the effort level partway through a conversation without invalidating the prompt cache.
  </Card>

  <Card title="Refusals and fallback" icon="shield" href="https://platform.claude.com/docs/en/build-with-claude/refusals-and-fallback">
    Handle classifier refusals and retry on another Claude model.
  </Card>

  <Card title="Adaptive thinking" icon="brain" href="https://platform.claude.com/docs/en/build-with-claude/thinking/adaptive">
    The only thinking mode on Claude Fable 5.1. Steer depth with `effort`.
  </Card>
</CardGroup>

## Reference

<CardGroup cols={3}>
  <Card title="System prompt" icon="text" href="https://platform.claude.com/docs/en/release-notes/system-prompts/claude-fable-5-1">
    The system prompt Claude Fable 5.1 uses on claude.ai and the Claude apps.
  </Card>

  <Card title="System card" icon="file" href="https://www.anthropic.com/claude-fable-5-1-mythos-5-1-system-card">
    Safety evaluations and deployment decisions for Claude Fable 5.1 and Claude Mythos 5.1.
  </Card>

  <Card title="Pricing" icon="coins" href="https://platform.claude.com/docs/en/about-claude/pricing">
    Full price list, including batch discounts and prompt caching rates.
  </Card>

  <Card title="Model IDs and versioning" icon="fingerprint" href="https://platform.claude.com/docs/en/about-claude/models/model-ids-and-versions">
    How model IDs, aliases, and pinned snapshots work.
  </Card>

  <Card title="Model deprecations" icon="clock" href="https://platform.claude.com/docs/en/about-claude/model-deprecations">
    Lifecycle status and retirement commitments for every Claude model.
  </Card>
</CardGroup>